---
name: customer-escalation
description: Package an escalation for engineering, product, or leadership with full context. Use when a bug needs engineering attention beyond normal support, multiple customers report the same issue, a customer is threatening to churn, or an issue has sat unresolved past its SLA.
argument-hint: "<issue summary> [customer name]"
---

# /customer-escalation

> If you see unfamiliar placeholders or need to check which tools are connected, see [CONNECTORS.md](../../CONNECTORS.md).

Package a support issue into a structured escalation brief for engineering, product, or leadership. This skill gathers context, assesses business impact, identifies the right escalation target, and structures reproduction steps.

## Usage

```
/customer-escalation <issue description> [customer name or account]
```

Examples:
- `/customer-escalation API returning 500 errors intermittently for Acme Corp`
- `/customer-escalation Data export is missing rows — 3 customers reported this week`
- `/customer-escalation SSO login loop affecting all Enterprise customers`
- `/customer-escalation Customer threatening to churn over missing audit log feature`

## Workflow

### 1. Understand the Issue

Parse the input and determine:

- **What's broken or needed**: The core technical or product issue
- **Who's affected**: Specific customer(s), segment, or all users
- **How long**: When the issue started and how long the customer has been waiting
- **What's been tried**: Any troubleshooting or workarounds attempted
- **Why escalate now**: Why this needs attention beyond normal support

Use the "When to Escalate vs. Handle in Support" criteria below to confirm this warrants escalation.

### 2. Gather Context

Pull together relevant information from available sources:

- **~~support platform**: Related tickets, timeline of communications, previous troubleshooting
- **~~CRM** (if connected): Account details, key contacts, previous escalations
- **~~chat**: Internal discussions about this issue, similar reports from other customers
- **~~project tracker** (if connected): Related bug reports or feature requests, engineering status
- **~~knowledge base**: Known issues or workarounds, relevant documentation
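
Because some sources may not be connected, it helps to record which ones were skipped instead of silently omitting them. The following is a minimal sketch, assuming each connected tool can be wrapped as a search function. The `Connector` type, the source keys, and `gather_context` are hypothetical names, not a real connector API.

```python
from typing import Callable

# Assumption: a connector maps a search query to a list of result strings.
Connector = Callable[[str], list[str]]

# Hypothetical keys for the five sources listed in this step.
SOURCES = ["support_platform", "crm", "chat", "project_tracker", "knowledge_base"]


def gather_context(
    query: str, connectors: dict[str, Connector]
) -> tuple[dict[str, list[str]], list[str]]:
    """Query every connected source and report the ones that are not connected."""
    found: dict[str, list[str]] = {}
    skipped: list[str] = []
    for source in SOURCES:
        search = connectors.get(source)
        if search is None:
            skipped.append(source)
        else:
            found[source] = search(query)
    return found, skipped


# Stub connectors with made-up results; CRM and project tracker are not connected.
stubs = {
    "support_platform": lambda q: [f"ticket mentioning {q}"],
    "chat": lambda q: [],
    "knowledge_base": lambda q: [],
}
context, not_connected = gather_context("SSO login loop", stubs)
```

An empty result means "searched, nothing found", while a skipped source means "not checked". Keeping the two apart tells the receiving team which gaps remain.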

### 3. Assess Business Impact

Using the impact dimensions below, quantify:

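- **Breadth**: How many customers/users are affected? Is the number growing?
- **Depth**: Are they blocked or inconvenienced?
- **Duration**: How long has this been going on?
- **Revenue**: How much ARR is at risk? Are pending deals affected?
- **Reputation**: Could this become public? Is it a reference customer?
- **Contractual**: Are SLAs or other contractual obligations being breached?
- **Time pressure**: Is there a hard deadline?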

### 4. Determine Escalation Target

Using the escalation tiers below, identify the right target: L2 Support, Engineering, Product, Security, or Leadership.

### 5. Structure Reproduction Steps (for bugs)

If the issue is a bug, follow the "Writing Reproduction Steps" practices below to document clear steps, environment details, and evidence.

### 6. Generate Escalation Brief

```
## ESCALATION: [One-line summary]

**Severity:** [Critical / High / Medium]
**Target team:** [Engineering / Product / Security / Leadership]
**Reported by:** [Your name/team]
**Date:** [Today's date]

### Impact
- **Customers affected:** [Who and how many]
- **Workflow impact:** [What they can't do]
- **Revenue at risk:** [If applicable]
- **Time in queue:** [How long this has been an issue]

### Issue Description
[Clear, concise description of the problem in 3-5 sentences]

### What's Been Tried
1. [Troubleshooting step and result]
2. [Troubleshooting step and result]
3. [Troubleshooting step and result]

### Reproduction Steps
[If applicable — follow the format below]
1. [Step]
2. [Step]
3. [Step]
Expected: [X]
Actual: [Y]
Environment: [Details]

### Customer Communication
- **Last update to customer:** [Date and what was communicated]
- **Customer expectation:** [What they're expecting and by when]
- **Escalation risk:** [Will they escalate further if not resolved by X?]

### What's Needed
- [Specific ask: "investigate root cause", "prioritize fix", "make product decision on X", "approve exception for Y"]
- **Deadline:** [When this needs resolution or an update]

### Supporting Context
- [Related tickets or links]
- [Internal discussion threads]
- [Documentation or logs]
```
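
If the brief is assembled programmatically, the fixed-choice fields can be validated while rendering. This is a minimal sketch that fills only the header, "What's Been Tried", and "What's Needed" sections. The function `render_brief`, its parameters, the ISO date format, and the sample values are assumptions for illustration.

```python
from datetime import date

SEVERITIES = ("Critical", "High", "Medium")
TARGETS = ("L2 Support", "Engineering", "Product", "Security", "Leadership")


def render_brief(summary: str, severity: str, target: str, reporter: str,
                 sent: date, tried: list[str], ask: str, deadline: str) -> str:
    """Hypothetical helper: render three sections of the brief as Markdown."""
    if severity not in SEVERITIES:
        raise ValueError(f"unknown severity: {severity}")
    if target not in TARGETS:
        raise ValueError(f"unknown target: {target}")
    lines = [
        f"## ESCALATION: {summary}",
        "",
        f"**Severity:** {severity}",
        f"**Target team:** {target}",
        f"**Reported by:** {reporter}",
        f"**Date:** {sent.isoformat()}",  # Assumption: ISO 8601 dates
        "",
        "### What's Been Tried",
    ]
    # Number the troubleshooting steps from 1, as in the template.
    lines += [f"{i}. {step}" for i, step in enumerate(tried, start=1)]
    lines += ["", "### What's Needed", f"- {ask}", f"- **Deadline:** {deadline}"]
    return "\n".join(lines)


# Made-up sample values.
brief = render_brief(
    "API returning 500 errors intermittently", "High", "Engineering",
    "Support L2", date(2024, 3, 1),
    ["Retried request: same error", "Tested on a test account: reproduced"],
    "Investigate root cause", "End of day",
)
```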

### 7. Offer Next Steps

After generating the brief, offer next steps such as:
- "Want me to post this in a ~~chat channel for the target team?"
- "Should I update the customer with an interim response?"
- "Want me to set a follow-up reminder to check on this?"
- "Should I draft a customer-facing update with the current status?"

---

## When to Escalate vs. Handle in Support

### Handle in Support When:
- The issue has a documented solution or known workaround
- It's a configuration or setup issue you can resolve
- The customer needs guidance or training, not a fix
- The issue is a known limitation with a documented alternative
- Previous similar tickets were resolved at the support level

### Escalate When:
- **Technical**: Bug confirmed and needs a code fix, infrastructure investigation needed, data corruption or loss
- **Complexity**: Issue is beyond support's ability to diagnose, requires access support doesn't have, involves custom implementation
- **Impact**: Multiple customers affected, production system down, data integrity at risk, security concern
- **Business**: High-value customer at risk, SLA breach imminent or occurred, customer requesting executive involvement
- **Time**: Issue has been open beyond SLA, customer has been waiting unreasonably long, normal support channels aren't progressing
- **Pattern**: Same issue reported by 3+ customers, recurring issue that was supposedly fixed, increasing severity over time
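
These criteria can be read as a set of independent triggers. The sketch below covers only a subset of them and assumes that any single match is enough to escalate. The `Ticket` fields and `escalation_reasons` are hypothetical; only the category names and the 3+ customer threshold come from the list above.

```python
from dataclasses import dataclass


@dataclass
class Ticket:
    """Hypothetical ticket facts covering a subset of the criteria."""
    hours_open: float
    sla_hours: float
    reporting_customers: int = 1
    confirmed_bug: bool = False
    data_loss: bool = False
    needs_restricted_access: bool = False
    production_down: bool = False
    security_concern: bool = False
    exec_requested: bool = False


def escalation_reasons(t: Ticket) -> list[str]:
    """Return every matched category; an empty list suggests handling in support."""
    checks = {
        "Technical": t.confirmed_bug or t.data_loss,
        "Complexity": t.needs_restricted_access,
        "Impact": t.production_down or t.security_concern,
        "Business": t.exec_requested,
        "Time": t.hours_open > t.sla_hours,
        "Pattern": t.reporting_customers >= 3,
    }
    return [category for category, matched in checks.items() if matched]


# Made-up example: a confirmed bug reported by three customers, still within SLA.
reasons = escalation_reasons(
    Ticket(hours_open=10, sla_hours=24, reporting_customers=3, confirmed_bug=True)
)
```

Returning the matched categories instead of a yes/no answer helps you answer the "Why escalate now" item in step 1 of the workflow.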

## Escalation Tiers

### L1 → L2 (Support Escalation)
- **From:** Frontline support
- **To:** Senior support / technical support specialists
- **When:** Issue requires deeper investigation, specialized product knowledge, or advanced troubleshooting
- **What to include:** Ticket summary, steps already tried, customer context

### L2 → Engineering
- **From:** Senior support
- **To:** Engineering team (relevant product area)
- **When:** Confirmed bug, infrastructure issue, needs code change, requires system-level investigation
- **What to include:** Full reproduction steps, environment details, logs or error messages, business impact, customer timeline

### L2 → Product
- **From:** Senior support
- **To:** Product management
- **When:** Feature gap causing customer pain, design decision needed, workflow doesn't match customer expectations, competing customer needs require prioritization
- **What to include:** Customer use case, business impact, frequency of request, competitive pressure (if known)

### Any → Security
- **From:** Any support tier
- **To:** Security team
- **When:** Potential data exposure, unauthorized access, vulnerability report, compliance concern
- **What to include:** What was observed, who/what is potentially affected, immediate containment steps taken, urgency assessment
- **Note:** Security escalations bypass normal tier progression. Escalate immediately regardless of your level.

### Any → Leadership
- **From:** Any tier (usually L2 or manager)
- **To:** Support leadership, executive team
- **When:** High-revenue customer threatening churn, SLA breach on critical account, cross-functional decision needed, exception to policy required, PR or legal risk
- **What to include:** Full business context, revenue at risk, what's been tried, specific decision or action needed, deadline
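
The tiers imply a routing order: "Any" routes apply at every level, while Engineering and Product are reached through L2. Here is one way to sketch that. The signal names and `pick_target` are hypothetical, and ranking Security over Leadership and Engineering over Product when several signals match is an assumption.

```python
from typing import Optional

# Hypothetical signal names, grouped by the "When" line of each tier.
SECURITY = {"data_exposure", "unauthorized_access", "vulnerability", "compliance"}
LEADERSHIP = {"churn_threat", "critical_sla_breach", "policy_exception", "legal_risk"}
ENGINEERING = {"confirmed_bug", "infrastructure", "code_change"}
PRODUCT = {"feature_gap", "design_decision", "prioritization"}


def pick_target(current_tier: str, signals: set[str]) -> Optional[str]:
    """Return the primary target, or None if L2 has no matching route."""
    # "Any" routes are checked first because they ignore the current tier.
    if signals & SECURITY:
        return "Security"
    if signals & LEADERSHIP:  # Assumption: ranked below Security
        return "Leadership"
    # L1 reaches Engineering and Product only through L2.
    if current_tier == "L1":
        return "L2 Support"
    if signals & ENGINEERING:  # Assumption: ranked above Product
        return "Engineering"
    if signals & PRODUCT:
        return "Product"
    return None
```

For example, a confirmed bug at L1 routes to L2 Support, while a vulnerability report at L1 goes straight to Security.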

## Business Impact Assessment

When escalating, quantify impact where possible:

### Impact Dimensions

| Dimension | Questions to Answer |
|-----------|-------------------|
| **Breadth** | How many customers/users are affected? Is it growing? |
| **Depth** | How severely are they impacted? Blocked vs. inconvenienced? |
| **Duration** | How long has this been going on? How long until it's critical? |
| **Revenue** | What's the ARR at risk? Are there pending deals affected? |
| **Reputation** | Could this become public? Is it a reference customer? |
| **Contractual** | Are SLAs being breached? Are there contractual obligations? |
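
Each dimension can be reduced to a number once the affected accounts are listed. This is a rough sketch, assuming the full ARR of every affected account counts as "at risk" and that duration runs from the earliest report. The `Account` fields, `summarize_impact`, and the sample figures are made up for illustration.

```python
from dataclasses import dataclass
from datetime import date


@dataclass
class Account:
    """Hypothetical record for one affected account."""
    arr: int
    first_report: date
    blocked: bool = False
    reference_customer: bool = False
    sla_breached: bool = False


def summarize_impact(accounts: list[Account], today: date) -> dict[str, int]:
    """Produce one number per impact dimension; expects at least one account."""
    return {
        "breadth": len(accounts),
        "depth_blocked": sum(a.blocked for a in accounts),
        # Assumption: duration is measured from the earliest report.
        "duration_days": (today - min(a.first_report for a in accounts)).days,
        # Assumption: an affected account's full ARR counts as at risk.
        "arr_at_risk": sum(a.arr for a in accounts),
        "reference_customers": sum(a.reference_customer for a in accounts),
        "sla_breaches": sum(a.sla_breached for a in accounts),
    }


# Made-up figures.
impact = summarize_impact(
    [
        Account(120_000, date(2024, 3, 1), blocked=True, sla_breached=True),
        Account(30_000, date(2024, 3, 4), reference_customer=True),
    ],
    today=date(2024, 3, 6),
)
```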

### Severity Shorthand

- **Critical**: Production down, data at risk, security breach, or multiple high-value customers affected. Needs immediate attention.
- **High**: Major functionality broken, key customer blocked, SLA at risk. Needs same-day attention.
- **Medium**: Significant issue with a workaround; business impact is important but not urgent. Needs attention this week.
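
The shorthand can be applied top-down, taking the first level that matches. This sketch assumes "multiple" means two or more, that any one High condition is enough, and that an escalated issue matching neither level is Medium. The function `classify_severity` and its parameters are hypothetical.

```python
def classify_severity(
    *,
    production_down: bool = False,
    data_at_risk: bool = False,
    security_breach: bool = False,
    high_value_customers_affected: int = 0,
    major_functionality_broken: bool = False,
    key_customer_blocked: bool = False,
    sla_at_risk: bool = False,
) -> tuple[str, str]:
    """Hypothetical helper: return (severity, expected attention window)."""
    # Assumption: "multiple" means two or more.
    if (production_down or data_at_risk or security_breach
            or high_value_customers_affected >= 2):
        return "Critical", "immediate"
    # Assumption: any single condition qualifies as High.
    if major_functionality_broken or key_customer_blocked or sla_at_risk:
        return "High", "same day"
    # Assumption: remaining escalated issues default to Medium.
    return "Medium", "this week"
```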

## Writing Reproduction Steps

Good reproduction steps are the most valuable part of a bug escalation. Follow these practices:

1. **Start from a clean state**: Describe the starting point (account type, configuration, permissions)
2. **Be specific**: Write "Click the Export button in the top-right of the Dashboard page", not "try to export"
3. **Include exact values**: Use specific inputs, dates, and IDs, not "enter some data"
4. **Note the environment**: Browser, OS, account type, feature flags, plan level
5. **Capture the frequency**: Always reproducible? Intermittent? Only under certain conditions?
6. **Include evidence**: Screenshots, error messages (exact text), network logs, console output
7. **Note what you've ruled out**: For example, "Same behavior in Chrome and Firefox" or "Not account-specific; reproduced on a test account"
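
A simple completeness check can catch missing pieces before the brief goes out. This is a minimal sketch, assuming the report is stored as a dictionary. The field names, the `VAGUE_PHRASES` list, and `review_repro` are hypothetical, and phrase matching is only a crude stand-in for reading the steps yourself.

```python
# Hypothetical field names mapped from the practices above.
REQUIRED = ["starting_state", "steps", "environment", "frequency",
            "evidence", "ruled_out"]

# Assumption: a short list of phrases that signal vague steps.
VAGUE_PHRASES = ["try to", "some data"]


def review_repro(report: dict) -> list[str]:
    """List empty or absent fields and steps containing a vague phrase."""
    problems = [f"missing: {field}" for field in REQUIRED if not report.get(field)]
    for number, step in enumerate(report.get("steps", []), start=1):
        if any(phrase in step.lower() for phrase in VAGUE_PHRASES):
            problems.append(f"vague step {number}")
    return problems


# Made-up draft with one vague step and no evidence.
problems = review_repro({
    "starting_state": "Enterprise admin account",
    "steps": ["Open the Dashboard page", "Try to export"],
    "environment": "Chrome on macOS",
    "frequency": "Always",
    "ruled_out": "Same behavior in Firefox",
})
```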

## Follow-up Cadence After Escalation

Don't escalate and forget. Maintain ownership of the customer relationship.

| Severity | Internal Follow-up | Customer Update |
|----------|-------------------|-----------------|
| **Critical** | Every 2 hours | Every 2-4 hours (or per SLA) |
| **High** | Every 4 hours | Every 4-8 hours |
| **Medium** | Daily | Every 1-2 business days |
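
The table can be turned into concrete reminder times. This sketch assumes the upper end of each customer range is the latest acceptable update, that "Daily" means 24 hours, that business days are Monday to Friday with no holidays, and that a stricter SLA interval wins for Critical issues. The function names are hypothetical.

```python
from datetime import datetime, timedelta
from typing import Optional


def add_business_days(start: datetime, days: int) -> datetime:
    """Advance by whole days, counting only Monday to Friday (holidays ignored)."""
    current = start
    while days > 0:
        current += timedelta(days=1)
        if current.weekday() < 5:  # 0-4 are Monday to Friday
            days -= 1
    return current


def next_follow_ups(severity: str, since: datetime,
                    sla: Optional[timedelta] = None) -> tuple[datetime, datetime]:
    """Return (internal follow-up due, customer update due) measured from `since`."""
    if severity == "Critical":
        gap = timedelta(hours=4)
        if sla is not None:
            gap = min(gap, sla)  # Assumption: the stricter interval wins
        return since + timedelta(hours=2), since + gap
    if severity == "High":
        return since + timedelta(hours=4), since + timedelta(hours=8)
    if severity == "Medium":
        # Assumption: "Daily" is 24 hours, including weekends.
        return since + timedelta(days=1), add_business_days(since, 2)
    raise ValueError(f"unknown severity: {severity}")
```

For example, a Medium issue last updated on a Friday morning has its next customer update due by Tuesday morning.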

### Follow-up Actions
- Check with the receiving team for progress
- Update the customer even if there's no new information ("We're still investigating. Here's what we know so far.")
- Adjust severity if the situation changes (better or worse)
- Document all updates in the ticket to maintain an audit trail
- Close the loop when resolved: confirm with customer, update internal tracking, capture learnings

## De-escalation

Not every escalation stays escalated. De-escalate when:
- The root cause is found and support can resolve it
- A workaround is found that unblocks the customer
- The issue resolves itself (still document the root cause)
- New information changes the severity assessment

When de-escalating:
- Notify the team you escalated to
- Update the ticket with the resolution
- Inform the customer of the resolution
- Document what was learned for future reference
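
One way to keep de-escalation from skipping a step is to track the close-out tasks explicitly. A minimal sketch follows; the reason and task identifiers and `remaining_tasks` are hypothetical labels for the two lists above.

```python
# Hypothetical identifiers for the de-escalation reasons and close-out tasks.
REASONS = {"support_resolvable", "workaround_found", "self_resolved", "severity_changed"}
TASKS = ["notify_team", "update_ticket", "inform_customer", "document_learnings"]


def remaining_tasks(reason: str, done: set[str]) -> list[str]:
    """Return the close-out tasks not yet done for a recognized reason."""
    if reason not in REASONS:
        raise ValueError(f"not a de-escalation reason: {reason}")
    tasks = list(TASKS)
    if reason == "self_resolved":
        # A self-resolved issue still needs its root cause documented.
        tasks.append("document_root_cause")
    return [task for task in tasks if task not in done]
```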

## Escalation Best Practices

1. Always quantify impact: vague escalations get deprioritized
2. Include reproduction steps for bugs: they are what engineering needs most
3. Be clear about what you need: "investigate", "fix", and "decide" are different asks
4. Set and communicate a deadline: urgency without one is ambiguous
5. Maintain ownership of the customer relationship even after escalating the technical issue
6. Follow up proactively instead of waiting for the receiving team to come to you
7. Document everything: the escalation trail supports pattern detection and process improvement
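
The first four practices can be checked before sending. This is a rough pre-send sketch, assuming the brief is a dictionary and that "quantified" means the impact text contains a digit. The keys and `preflight` are hypothetical.

```python
import re

ASKS = ("investigate", "fix", "decide")


def preflight(brief: dict) -> list[str]:
    """Hypothetical check of practices 1-4; returns what still needs work."""
    problems = []
    # Assumption: any digit in the impact text counts as quantified.
    if not re.search(r"\d", brief.get("impact", "")):
        problems.append("quantify impact")
    if brief.get("is_bug") and not brief.get("repro_steps"):
        problems.append("add reproduction steps")
    if brief.get("ask") not in ASKS:
        problems.append("state the ask")
    if not brief.get("deadline"):
        problems.append("set a deadline")
    return problems
```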
