---
name: customer-research
description: Multi-source research on a customer question or topic with source attribution. Use when a customer asks something you need to look up, when investigating whether a bug has been reported before, when checking what a specific account was previously told, or when gathering background before drafting a response.
argument-hint: "<question or topic>"
---

# /customer-research

> If you see unfamiliar placeholders or need to check which tools are connected, see [CONNECTORS.md](../../CONNECTORS.md).

Multi-source research on a customer question, product topic, or account-related inquiry. Synthesizes findings from all available sources, attributes each finding to its source, and assigns an explicit confidence level.

## Usage

```
/customer-research <question or topic>
```

## Workflow

### 1. Parse the Research Request

Identify what type of research is needed:
- **Customer question**: Something a customer has asked that needs an answer (e.g., "Does our product support SSO with Okta?")
- **Issue investigation**: Background on a reported problem (e.g., "Has this bug been reported before? What's the known workaround?")
- **Account context**: History with a specific customer (e.g., "What did we tell Acme Corp last time they asked about this?")
- **Topic research**: General topic relevant to support work (e.g., "Best practices for webhook retry logic")

Before searching, clarify what you're actually trying to find:
- Is this a factual question with a definitive answer?
- Is this a contextual question requiring multiple perspectives?
- Is this an exploratory question where the scope is still being defined?
- Who is the audience for the answer (internal team, customer, leadership)?

### 2. Search Available Sources

Search the source tiers below in order, skipping any source that isn't connected. Don't stop at the first result; cross-reference it against other sources.

**Tier 1 — Official Internal Sources (highest confidence):**
- ~~knowledge base (if connected): product docs, runbooks, FAQs, policy documents
- ~~cloud storage: internal documents, specs, guides, past research
- Product roadmap (internal-facing): feature timelines, priorities

**Tier 2 — Organizational Context:**
- ~~CRM notes: account notes, activity history, previous answers, opportunity details
- ~~support platform (if connected): previous resolutions, known issues, workarounds
- Meeting notes: previous discussions, decisions, commitments

**Tier 3 — Team Communications:**
- ~~chat: search for the topic in relevant channels; check if teammates have discussed or answered this before
- ~~email: search for previous correspondence on this topic
- Calendar notes: meeting agendas and post-meeting notes

**Tier 4 — External Sources:**
- Web search: official documentation, blog posts, community forums
- Public knowledge bases, help centers, release notes
- Third-party documentation: integration partners, complementary tools

**Tier 5 — Inferred or Analogical (use when direct sources don't yield answers):**
- Similar situations: how similar questions were handled before
- Analogous customers: what worked for comparable accounts
- General best practices: industry standards and norms
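
The tiered search above can be sketched in Python. This is a minimal illustration, not how the connectors actually work: `Finding`, `search_tiers`, and the idea that each connected tool is wrapped in a function that returns text snippets are all hypothetical.

```python
from dataclasses import dataclass
from typing import Callable


@dataclass(frozen=True)
class Finding:
    """Hypothetical record that keeps each snippet tied to its source."""
    tier: int  # 1 (official internal) through 5 (inferred)
    source: str
    text: str


# Assumption: each connected tool is wrapped as query -> list of snippets.
SearchFn = Callable[[str], list[str]]


def search_tiers(query: str, connected: dict[int, dict[str, SearchFn]]) -> list[Finding]:
    def run(tier: int) -> list[Finding]:
        # Tiers with nothing connected simply contribute no findings.
        return [
            Finding(tier, name, hit)
            for name, search in connected.get(tier, {}).items()
            for hit in search(query)
        ]

    findings: list[Finding] = []
    # Query every direct tier so results can be cross-referenced.
    for tier in (1, 2, 3, 4):
        findings.extend(run(tier))
    # Fall back to inference only when direct sources yield nothing.
    if not findings:
        findings.extend(run(5))
    return findings


# Placeholder sources for illustration only.
connected = {
    1: {"knowledge base": lambda q: ["doc snippet"]},
    3: {"chat": lambda q: ["chat snippet"]},
    5: {"similar cases": lambda q: ["analogy"]},
}
print([f.tier for f in search_tiers("SSO with Okta", connected)])  # [1, 3]
```

The loop has no early exit, so a Tier 1 hit is still compared against lower tiers.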

### 3. Synthesize Findings

Compile results into a structured research brief:

```
## Research: [Question/Topic]

### Answer
[Clear, direct answer to the question — lead with the bottom line]

**Confidence:** [High / Medium / Low]
[Explain what drives the confidence level]

### Key Findings

**From [Source 1]:**
- [Finding with specific detail]
- [Finding with specific detail]

**From [Source 2]:**
- [Finding with specific detail]

### Context & Nuance
[Any caveats, edge cases, or additional context that matters]

### Sources
1. [Source name/link] — [what it contributed]
2. [Source name/link] — [what it contributed]
3. [Source name/link] — [what it contributed]

### Gaps & Unknowns
- [What couldn't be confirmed]
- [What might need verification from a subject matter expert]

### Recommended Next Steps
- [Action if the answer needs to go to a customer]
- [Action if further research is needed]
- [Who to consult for verification if needed]
```
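
One way to catch an incomplete brief before sharing it is to check it against the template's headings. A minimal sketch, assuming the brief is Markdown text that uses the headings above verbatim; the `missing_parts` helper is hypothetical.

```python
import re

# Section headings taken from the research brief template.
REQUIRED_SECTIONS = [
    "Answer",
    "Key Findings",
    "Context & Nuance",
    "Sources",
    "Gaps & Unknowns",
    "Recommended Next Steps",
]


def missing_parts(brief: str) -> list[str]:
    """Hypothetical helper: list template parts absent from a brief."""
    # Assumption: sections are level-3 Markdown headings ("### ...").
    headings = {
        line[4:].strip() for line in brief.splitlines() if line.startswith("### ")
    }
    missing = [name for name in REQUIRED_SECTIONS if name not in headings]
    # The confidence label must be followed by a value on the same line.
    if not re.search(r"^\*\*Confidence:\*\*[ \t]*\S", brief, re.MULTILINE):
        missing.append("Confidence")
    return missing


draft = "### Answer\nYes.\n\n**Confidence:** High\n\n### Sources\n1. Docs\n"
print(missing_parts(draft))
```

This checks only that each part is present, not that its content is accurate.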

### 4. Handle Insufficient Sources

If no connected sources yield results:

- Perform web research on the topic
- Ask the user for internal context:
  - "I couldn't find this in connected sources. Do you have internal docs or knowledge base articles about this?"
  - "Has your team discussed this topic before? Any ~~chat channels I should check?"
  - "Is there a subject matter expert who would know the answer?"
- Be transparent about limitations:
  - "This answer is based on web research only — please verify against your internal documentation before sharing with the customer."
  - "I found a possible answer but couldn't confirm it from an authoritative internal source."

### 5. Customer-Facing Considerations

If the research is to answer a customer question:

- Flag answers that touch on product roadmap, pricing, legal, or security topics, since these may need review
- Note if the answer differs from what the customer was previously told
- Suggest appropriate caveats for the customer-facing response
- Offer to draft the customer response: "Want me to draft a response to the customer based on these findings?"

### 6. Knowledge Capture

After research is complete, suggest capturing the knowledge:

- "Should I save these findings to your knowledge base for future reference?"
- "Want me to create a FAQ entry based on this research?"
- "This might be worth documenting — should I draft a runbook entry?"

Capturing findings builds institutional knowledge and keeps teammates from repeating the same research.

---

## Source Prioritization and Confidence

### Confidence by Source Tier

| Tier | Source Type | Confidence | Notes |
|------|-------------|------------|-------|
| 1 | Official internal docs, KB, policies | **High** | Trust unless clearly outdated — check dates |
| 2 | CRM, support tickets, meeting notes | **Medium-High** | May be subjective or incomplete |
| 3 | Chat, email, calendar notes | **Medium** | Informal, may be out of context or speculative |
| 4 | Web, forums, third-party docs | **Low-Medium** | May not reflect your specific situation |
| 5 | Inference, analogies, best practices | **Low** | Clearly flag as inference, not fact |

### Confidence Levels

Always assign and communicate a confidence level:

**High Confidence:**
- Answer confirmed by official documentation or authoritative source
- Multiple sources corroborate the same answer
- Information is current (verified within a reasonable timeframe)
- "I'm confident this is accurate based on [source]."

**Medium Confidence:**
- Answer found in informal sources (chat, email) but not official docs
- Single source without corroboration
- Information may be slightly outdated but likely still valid
- "Based on [source], this appears to be the case, but I'd recommend confirming with [team/person]."

**Low Confidence:**
- Answer is inferred from related information
- Sources are outdated or potentially unreliable
- Contradictory information found across sources
- "I wasn't able to find a definitive answer. Based on [context], my best assessment is [answer], but this should be verified before sharing with the customer."

**Unable to Determine:**
- No relevant information found in any source
- Question requires specialized knowledge not available in sources
- "I couldn't find information about this. I recommend reaching out to [suggested expert/team] for a definitive answer."

### Handling Contradictions

When sources disagree:
1. Note the contradiction explicitly
2. Identify which source is more authoritative or more recent
3. Present both perspectives with context
4. Recommend how to resolve the discrepancy
5. If the answer is going to a customer, use the most conservative version until the discrepancy is resolved
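
The ranking and selection steps above can be sketched as follows. The `Claim` type, its `caution` score, and `resolve` are hypothetical, and ranking by authority first and recency second is an assumption; the sketch does not cover step 4, recommending how to resolve the discrepancy.

```python
from dataclasses import dataclass
from datetime import date


@dataclass(frozen=True)
class Claim:
    """Hypothetical record of one source's answer."""
    answer: str
    source: str
    tier: int       # lower means more authoritative
    verified: date
    caution: int    # assumption: higher means it promises less to the customer


def resolve(claims: list[Claim], customer_facing: bool) -> dict:
    """Expects at least one claim."""
    # Assumption: authority outranks recency; newer wins within a tier.
    ranked = sorted(claims, key=lambda c: (c.tier, -c.verified.toordinal()))
    conflict = len({c.answer for c in claims}) > 1
    if conflict and customer_facing:
        # Unresolved conflict: give the customer the most cautious answer.
        chosen = max(ranked, key=lambda c: c.caution)
    else:
        chosen = ranked[0]
    # Return every claim so all perspectives can be presented.
    return {"conflict": conflict, "use": chosen, "perspectives": ranked}


# Placeholder claims for illustration only.
claims = [
    Claim("supported", "product docs", 1, date(2024, 1, 10), caution=0),
    Claim("beta only", "chat thread", 3, date(2024, 3, 5), caution=1),
]
print(resolve(claims, customer_facing=False)["use"].answer)  # supported
print(resolve(claims, customer_facing=True)["use"].answer)   # beta only
```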

## When to Escalate vs. Answer Directly

### Answer Directly When:
- Official documentation clearly addresses the question
- Multiple reliable sources corroborate the answer
- The question is factual and non-sensitive
- The answer doesn't involve commitments, timelines, or pricing
- You've answered similar questions before with confirmed accuracy

### Escalate or Verify When:
- The answer involves product roadmap commitments or timelines
- The question concerns pricing, legal terms, or contract specifics
- The question concerns security, compliance, or data handling
- The answer could set a precedent or create expectations
- You found contradictory information in sources
- The question involves a specific customer's custom configuration
- The answer requires specialized expertise you don't have
- The customer is at risk and the wrong answer could exacerbate the situation
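
The two lists above can be combined into a single check. A minimal sketch, assuming the question has already been tagged by hand and that any one trigger is enough to escalate; the tag names and `escalation_reasons` are hypothetical.

```python
# Hypothetical tags, each drawn from the "Escalate or Verify" conditions.
ESCALATION_TRIGGERS = {
    "roadmap", "pricing", "legal", "contract", "security", "compliance",
    "data_handling", "precedent", "contradiction", "custom_config",
    "needs_expertise", "at_risk_customer",
}


def escalation_reasons(tags: set[str], documented: bool, corroborated: bool) -> list[str]:
    """Return reasons to escalate; an empty list means answer directly."""
    # Assumption: a single trigger outweighs good documentation.
    reasons = sorted(tags & ESCALATION_TRIGGERS)
    # Assumption: a direct answer needs official docs or corroboration.
    if not (documented or corroborated):
        reasons.append("unverified")
    return reasons


print(escalation_reasons({"sso"}, documented=True, corroborated=False))      # []
print(escalation_reasons({"pricing"}, documented=True, corroborated=True))   # ['pricing']
```

Returning reasons rather than a yes/no flag gives the person receiving the escalation a starting point.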

### Escalation Path:

Route the question to whoever owns the topic:

1. **Subject matter expert**: For technical or domain-specific questions
2. **Product team**: For roadmap, feature, or capability questions
3. **Legal/compliance**: For terms, privacy, security, or regulatory questions
4. **Billing/finance**: For pricing, invoice, or payment-related questions
5. **Engineering**: For custom configurations, bugs, or technical root causes
6. **Leadership**: For strategic decisions, exceptions, or high-stakes situations
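
Read as a routing table, the list above might look like this sketch. The topic tags and `route` function are hypothetical, and defaulting to a subject matter expert when nothing matches is an assumption.

```python
# Owners and topics follow the escalation list; tag spellings are hypothetical.
OWNERS = [
    ("Subject matter expert", {"technical", "domain"}),
    ("Product team", {"roadmap", "feature", "capability"}),
    ("Legal/compliance", {"terms", "privacy", "security", "regulatory"}),
    ("Billing/finance", {"pricing", "invoice", "payment"}),
    ("Engineering", {"custom_config", "bug", "root_cause"}),
    ("Leadership", {"strategy", "exception", "high_stakes"}),
]


def route(tags: set[str]) -> list[str]:
    """Return every owner whose topics overlap the question's tags."""
    matches = [owner for owner, topics in OWNERS if tags & topics]
    # Assumption: unmatched questions go to a subject matter expert.
    return matches or ["Subject matter expert"]


print(route({"pricing", "exception"}))  # ['Billing/finance', 'Leadership']
```

A question can span several topics, so the sketch returns all matching owners instead of only the first.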

## Research Documentation for Team Knowledge Base

After completing research, capture the knowledge for future use.

### When to Document:
- Question has come up before or likely will again
- Research took significant effort to compile
- Answer required synthesizing multiple sources
- Answer corrects a common misunderstanding
- Answer involves nuance that's easy to get wrong

### Documentation Format:
```
## [Question/Topic]

**Last Verified:** [date]
**Confidence:** [level]

### Answer
[Clear, direct answer]

### Details
[Supporting detail, context, and nuance]

### Sources
[Where this information came from]

### Related Questions
[Other questions this might help answer]

### Review Notes
[When to re-verify, what might change this answer]
```
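
To keep entries consistent, the template can be filled programmatically. A minimal sketch: `format_kb_entry` is hypothetical, and ISO dates and bulleted source lists are formatting assumptions.

```python
from datetime import date


def format_kb_entry(topic: str, verified: date, confidence: str, answer: str,
                    details: str, sources: list[str], related: list[str],
                    review_notes: str) -> str:
    """Hypothetical helper that renders the documentation template."""
    def bullets(items: list[str]) -> str:
        # Assumption: lists are rendered as Markdown bullets.
        return "\n".join(f"- {item}" for item in items)

    # Assumption: dates are written in ISO format (YYYY-MM-DD).
    header = (
        f"## {topic}\n\n"
        f"**Last Verified:** {verified.isoformat()}\n"
        f"**Confidence:** {confidence}"
    )
    sections = [
        ("Answer", answer),
        ("Details", details),
        ("Sources", bullets(sources)),
        ("Related Questions", bullets(related)),
        ("Review Notes", review_notes),
    ]
    body = "\n\n".join(f"### {title}\n{text}" for title, text in sections)
    return f"{header}\n\n{body}\n"


# Placeholder values for illustration only.
entry = format_kb_entry(
    "Example topic", date(2024, 1, 15), "Medium", "Short answer.",
    "Supporting detail.", ["Source A"], ["Related question"], "Re-verify next quarter.",
)
print(entry)
```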

### Knowledge Base Hygiene:
- Date-stamp all entries
- Flag entries that reference specific product versions or features
- Review and update entries quarterly
- Archive entries that are no longer relevant
- Tag entries for searchability (by topic, product area, customer segment)
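
These hygiene rules can be run as a periodic audit. A minimal sketch, assuming "quarterly" means 90 days; the `Entry` fields and `hygiene_actions` are hypothetical.

```python
from dataclasses import dataclass
from datetime import date, timedelta
from typing import Optional

REVIEW_INTERVAL = timedelta(days=90)  # assumption: one quarter is 90 days


@dataclass
class Entry:
    """Hypothetical knowledge base entry metadata."""
    title: str
    last_verified: Optional[date]
    tags: list[str]
    version_specific: bool  # references a specific product version or feature
    relevant: bool


def hygiene_actions(entry: Entry, today: date) -> list[str]:
    # An irrelevant entry is archived, so no other upkeep applies.
    if not entry.relevant:
        return ["archive"]
    actions = []
    if entry.last_verified is None:
        actions.append("add date stamp")
    elif today - entry.last_verified > REVIEW_INTERVAL:
        actions.append("review")
    if entry.version_specific:
        actions.append("flag version reference")
    if not entry.tags:
        actions.append("add tags")
    return actions


# Placeholder entry for illustration only.
stale = Entry("Webhook retries", date(2024, 1, 1), [], False, True)
print(hygiene_actions(stale, today=date(2024, 6, 1)))  # ['review', 'add tags']
```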
