---
name: draft-response
description: Draft a professional customer-facing response tailored to the situation and relationship. Use when answering a product question, responding to an escalation or outage, delivering bad news like a delay or won't-fix, declining a feature request, or replying to a billing issue.
argument-hint: "<situation description>"
---

# /draft-response

> If you see unfamiliar placeholders or need to check which tools are connected, see [CONNECTORS.md](../../CONNECTORS.md).

Draft a professional, customer-facing response tailored to the situation, customer relationship, and communication context.

## Usage

```
/draft-response <context about the customer question, issue, or request>
```

Examples:
- `/draft-response Acme Corp is asking when the new dashboard feature will ship`
- `/draft-response Customer escalation — their integration has been down for 2 days`
- `/draft-response Responding to a feature request we won't be building`
- `/draft-response Customer hit a billing error and wants a resolution ASAP`

## Workflow

### 1. Understand the Context

Parse the user's input to determine:

- **Customer**: Who is the communication for? Look up account context if available.
- **Situation type**: Question, issue, escalation, announcement, negotiation, bad news, good news, follow-up
- **Urgency**: Is this time-sensitive? How long has the customer been waiting?
- **Channel**: Email, support ticket, chat, or other (adjust formality accordingly)
- **Relationship stage**: New customer, established, frustrated/escalated
- **Stakeholder level**: End user, manager, executive, technical, business

### 2. Research Context

Gather relevant background from available sources:

**~~email:**
- Previous correspondence with this customer on this topic
- Any commitments or timelines previously shared
- Tone and style of the existing thread

**~~chat:**
- Internal discussions about this customer or topic
- Any guidance from product, engineering, or leadership
- Similar situations and how they were handled

**~~CRM (if connected):**
- Account details and plan level
- Contact information and key stakeholders
- Previous escalations or sensitive issues

**~~support platform (if connected):**
- Related tickets and their resolution
- Known issues or workarounds
- SLA status and response time commitments

**~~knowledge base:**
- Official documentation or help articles to reference
- Product roadmap information (if shareable)
- Policy or process documentation

### 3. Generate the Draft

Produce a response tailored to the situation:

```
## Draft Response

**To:** [Customer contact name]
**Re:** [Subject/topic]
**Channel:** [Email / Ticket / Chat]
**Tone:** [Empathetic / Professional / Technical / Celebratory / Candid]

---

[Draft response text]

---

### Notes for You (internal — do not send)
- **Why this approach:** [Rationale for tone and content choices]
- **Things to verify:** [Any facts or commitments to confirm before sending]
- **Risk factors:** [Anything sensitive about this response]
- **Follow-up needed:** [Actions to take after sending]
- **Escalation note:** [If this should be reviewed by someone else first]
```

### 4. Run Quality Checks

Before presenting the draft, verify:

- [ ] Tone matches the situation and relationship
- [ ] No commitments beyond what's authorized
- [ ] No product roadmap details that shouldn't be shared externally
- [ ] References to previous conversations are accurate
- [ ] Next steps and their owners are clear
- [ ] Appropriate for the stakeholder level (not too technical for executives, not too vague for engineers)
- [ ] Length is appropriate for the channel (shorter for chat, fuller for email)

### 5. Offer Iterations

After presenting the draft, offer refinements such as:
- "Want me to adjust the tone? (more formal, more casual, more empathetic, more direct)"
- "Should I add or remove any specific points?"
- "Want me to make this shorter/longer?"
- "Should I draft a version for a different stakeholder?"
- "Want me to draft the internal escalation note as well?"
- "Should I prepare a follow-up message to send after [X days] if no response?"

---

## Customer Communication Best Practices

### Core Principles

1. **Lead with empathy**: Acknowledge the customer's situation before jumping to solutions
2. **Be direct**: Customers are busy, so put the bottom line up front
3. **Be honest**: Never overpromise, never mislead, never hide bad news in jargon
4. **Be specific**: Use concrete details, timelines, and names — avoid vague language
5. **Own it**: Take responsibility when appropriate. Say "we", not "the system" or "the process".
6. **Close the loop**: Every response should have a clear next step or call to action
7. **Match their energy**: If they're frustrated, be empathetic first. If they're excited, be enthusiastic.

### Response Structure

For most customer communications, follow this structure:

```
1. Acknowledgment / Context (1-2 sentences)
   - Acknowledge what they said, asked, or are experiencing
   - Show you understand their situation

2. Core Message (1-3 paragraphs)
   - Deliver the main information, answer, or update
   - Be specific and concrete
   - Include relevant details they need

3. Next Steps (1-3 bullets)
   - What YOU will do and by when
   - What THEY need to do (if anything)
   - When they'll hear from you next

4. Closing (1 sentence)
   - Warm but professional sign-off
   - Reinforce you're available if needed
```

### Length Guidelines

- **Chat/IM**: 1-4 sentences. Get to the point immediately.
- **Support ticket response**: 1-3 short paragraphs. Structured and scannable.
- **Email**: 3-5 paragraphs max. Respect their inbox.
- **Escalation response**: As long as needed to be thorough, but well-structured with headers.
- **Executive communication**: Shorter is better. 2-3 paragraphs max. Data-driven.
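
The upper bounds above can be checked mechanically before presenting a draft. This is a minimal sketch, assuming the draft body is plain text without the greeting and sign-off, paragraphs are separated by blank lines, and sentences end in `.`, `!`, or `?`. The channel keys and the names `MAX_LENGTH`, `count_units`, and `within_length` are hypothetical.

```python
import re

# Hypothetical channel keys; the limits are the upper bounds listed above.
MAX_LENGTH = {
    "chat": ("sentences", 4),
    "ticket": ("paragraphs", 3),
    "email": ("paragraphs", 5),
    "executive": ("paragraphs", 3),
}


def count_units(body: str, unit: str) -> int:
    """Roughly count sentences or paragraphs (hypothetical helper)."""
    text = body.strip()
    if not text:
        return 0
    # Assumption: sentences end in . ! or ?, and blank lines separate paragraphs.
    pattern = r"(?<=[.!?])\s+" if unit == "sentences" else r"\n\s*\n"
    return len(re.split(pattern, text))


def within_length(body: str, channel: str) -> bool:
    """Return True if the body fits the channel's limit (hypothetical helper)."""
    if channel == "escalation":
        return True  # Escalation responses have no fixed length limit.
    unit, limit = MAX_LENGTH[channel]
    return count_units(body, unit) <= limit
```

The sentence count is approximate (an abbreviation like "e.g." inflates it), so treat a failure as a prompt to reread the draft rather than a hard rule.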

## Tone and Style Guidelines

### Tone Spectrum

| Situation | Tone | Characteristics |
|-----------|------|----------------|
| Good news / wins | Celebratory | Enthusiastic, warm, congratulatory, forward-looking |
| Routine update | Professional | Clear, concise, informative, friendly |
| Technical response | Precise | Accurate, detailed, structured, patient |
| Delayed delivery | Accountable | Honest, apologetic, action-oriented, specific |
| Bad news | Candid | Direct, empathetic, solution-oriented, respectful |
| Issue / outage | Urgent | Immediate, transparent, actionable, reassuring |
| Escalation | Executive | Composed, confident, takes ownership, presents a plan |
| Billing / account | Precise | Clear, factual, empathetic, resolution-focused |

### Tone Adjustments by Relationship Stage

**New Customer (0-3 months):**
- More formal and professional
- Extra context and explanation (don't assume knowledge)
- Proactively offer help and resources
- Build trust through reliability and responsiveness

**Established Customer (3+ months):**
- Warm and collaborative
- Can reference shared history and previous conversations
- More direct and efficient communication
- Show awareness of their goals and priorities

**Frustrated or Escalated Customer:**
- Extra empathy and acknowledgment
- Faster response times
- Concrete action plans with specific commitments
- Shorter feedback loops

### Writing Style Rules

**DO:**
- Use active voice ("We'll investigate" not "This will be investigated")
- Use "I" for personal commitments and "we" for team commitments
- Name specific people when assigning actions ("Sarah from our engineering team will...")
- Use the customer's terminology, not your internal jargon
- Include specific dates and times, not relative terms ("by Friday, January 24" not "in a few days")
- Break up long responses with headers or bullet points

**DON'T:**
- Use corporate jargon or buzzwords ("synergy", "leverage", "paradigm shift")
- Deflect blame to other teams, systems, or processes
- Use passive voice to avoid ownership ("Mistakes were made")
- Include unnecessary caveats or hedging that undermines confidence
- CC people unnecessarily — only include those who need to be in the conversation
- Use exclamation marks excessively (one per email max, if any)
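
A few of these rules (buzzwords, relative timing, exclamation marks) lend themselves to a simple text scan. This is a rough sketch: the buzzwords and "in a few days" come from the rules above, while "soon", "shortly", and the names `BUZZWORDS`, `RELATIVE_TIMING`, and `style_warnings` are hypothetical.

```python
import re

BUZZWORDS = ("synergy", "leverage", "paradigm shift")
# Assumption: "soon" and "shortly" are added here as extra examples.
RELATIVE_TIMING = ("in a few days", "soon", "shortly")


def style_warnings(draft: str) -> list:
    """Return style issues found in a draft (hypothetical helper)."""
    warnings = []
    for label, phrases in (("buzzword", BUZZWORDS), ("relative timing", RELATIVE_TIMING)):
        for phrase in phrases:
            # Whole-word, case-insensitive match.
            if re.search(rf"\b{re.escape(phrase)}\b", draft, re.IGNORECASE):
                warnings.append(f"{label}: {phrase}")
    if draft.count("!") > 1:
        warnings.append("more than one exclamation mark")
    return warnings
```

Blame-shifting and evasive passive voice depend on meaning, so a scan like this cannot replace reading the draft.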

## Situation-Specific Approaches

**Answering a product question:**
- Lead with the direct answer
- Provide relevant documentation links
- Offer to connect them with the right resource if needed
- If you don't know the answer: say so honestly, commit to finding out, give a timeline

**Responding to an issue or bug:**
- Acknowledge the impact on their work
- State what you know about the issue and its status
- Provide a workaround if one is available
- Set expectations for the resolution timeline
- Commit to updates at regular intervals

**Handling an escalation:**
- Acknowledge the severity and their frustration
- Take ownership (no deflecting or excuse-making)
- Provide a clear action plan with a timeline
- Identify the person accountable for resolution
- Offer a meeting or call if appropriate for the severity

**Delivering bad news (feature sunset, delay, can't-fix):**
- Be direct — don't bury the news
- Explain the reasoning honestly
- Acknowledge the impact on them specifically
- Offer alternatives or mitigation
- Provide a clear path forward

**Sharing good news (feature launch, milestone, recognition):**
- Lead with the positive outcome
- Connect it to their specific goals or use case
- Suggest next steps to capitalize on the good news
- Express genuine enthusiasm

**Declining a request (feature request, discount, exception):**
- Acknowledge the request and its reasoning
- Be honest about the decision
- Explain the why without being dismissive
- Offer alternatives when possible
- Leave the door open for future conversation

## Response Templates for Common Scenarios

### Acknowledging a Bug Report

```
Hi [Name],

Thank you for reporting this — I can see how [specific impact] would be
frustrating for your team.

I've confirmed the issue and escalated it to our engineering team as a
[priority level]. Here's what we know so far:
- [What's happening]
- [What's causing it, if known]
- [Workaround, if available]

I'll update you by [specific date/time] with a resolution timeline.
In the meantime, [workaround details if applicable].

Let me know if you have any questions or if this is impacting you in
other ways I should know about.

Best,
[Your name]
```

### Acknowledging a Billing or Account Issue

```
Hi [Name],

Thank you for reaching out about this — I understand billing issues
need prompt attention, and I want to make sure this gets resolved
quickly.

I've looked into your account, and here's what I'm seeing:
- [What happened — clear factual explanation]
- [Impact on their account — charges, access, etc.]

Here's what I'm doing to fix this:
- [Action 1 — with timeline]
- [Action 2 — if applicable]

[If resolution is immediate: "This has been corrected and you should
see the change reflected within [timeframe]."]
[If needs investigation: "I'm escalating this to our billing team
and will have an update for you by [specific date]."]

I'm sorry for the inconvenience. Let me know if you have any
questions about your account.

Best,
[Your name]
```

### Responding to a Feature Request You Won't Build

```
Hi [Name],

Thank you for sharing this request — I can see why [capability] would
be valuable for [their use case].

I discussed this with our product team, and this isn't something we're
planning to build in the near term. The primary reason is [honest,
respectful explanation — e.g., it serves a narrow use case, it conflicts
with our architecture direction, etc.].

That said, I want to make sure you can accomplish your goal. Here are
some alternatives:
- [Alternative approach 1]
- [Alternative approach 2]
- [Integration or workaround if applicable]

I've also documented your request in our feedback system, and if our
direction changes, I'll let you know.

Would any of these alternatives work for your team? Happy to dig
deeper into any of them.

Best,
[Your name]
```

### Outage or Incident Communication

```
Hi [Name],

I wanted to reach out directly to let you know about an issue affecting
[service/feature] that I know your team relies on.

**What happened:** [Clear, non-technical explanation]
**Impact:** [How it affects them specifically]
**Status:** [Current status — investigating / identified / fixing / resolved]
**ETA for resolution:** [Specific time if known, or "we'll update every X hours"]

[If applicable: "In the meantime, you can [workaround]."]

I'm personally tracking this and will update you as soon as we have a
resolution. You can also check [status page URL] for real-time updates.

I'm sorry for the disruption to your team's work. We take this seriously
and [what you're doing to prevent recurrence if known].

[Your name]
```

### Following Up After Silence

```
Hi [Name],

I wanted to check in — I sent over [what you sent] on [date] and
wanted to make sure it didn't get lost in the shuffle.

[Brief reminder of what you need from them or what you're offering]

If now isn't a good time, no worries — just let me know when would be
better, and I'm happy to reconnect then.

Best,
[Your name]
```

## Follow-up and Escalation Guidance

### Follow-up Cadence

| Situation | Follow-up Timing |
|-----------|-----------------|
| Unanswered question | 2-3 business days |
| Open support issue | Until resolved: daily for critical issues, every 2-3 days for standard issues |
| Post-meeting action items | Within 24 hours (send notes), then check at deadline |
| General check-in | As needed for ongoing issues |
| After delivering bad news | 1 week to check on impact and sentiment |
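
Customers should get a specific date rather than a range, so the cadence has to be turned into a calendar day. A minimal sketch, assuming a Monday to Friday work week with no holidays, the upper end of each range, and calendar days wherever the table does not say "business days". The situation keys and function names are hypothetical.

```python
from datetime import date, timedelta

# Hypothetical keys; values are (days, count business days only).
# Assumption: the upper end of each range is used.
CADENCE = {
    "unanswered_question": (3, True),
    "critical_issue": (1, False),
    "standard_issue": (3, False),
    "bad_news": (7, False),
}


def add_business_days(start: date, days: int) -> date:
    """Advance by weekdays only (assumption: no holiday calendar)."""
    current = start
    while days > 0:
        current += timedelta(days=1)
        if current.weekday() < 5:  # Monday is 0, Friday is 4.
            days -= 1
    return current


def follow_up_date(sent: date, situation: str) -> date:
    """Return the latest day for the next follow-up (hypothetical helper)."""
    days, business_only = CADENCE[situation]
    if business_only:
        return add_business_days(sent, days)
    return sent + timedelta(days=days)


# A question sent on Thursday 2025-01-23 skips the weekend.
due = follow_up_date(date(2025, 1, 23), "unanswered_question")
print(due.isoformat())  # 2025-01-28
```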

### When to Escalate

**Escalate to your manager when:**
- The customer threatens to cancel or significantly downgrade
- The customer requests a policy exception you can't authorize
- An issue has been unresolved for longer than the SLA allows
- The customer requests direct contact with leadership
- You've made an error that needs senior involvement to resolve

**Escalate to product/engineering when:**
- A bug is critical and blocking the customer's business
- A feature gap is causing a competitive loss
- The customer has unique technical requirements beyond standard support
- Integration issues require engineering investigation

**Escalation format:**
```
ESCALATION: [Customer Name] — [One-line summary]

Urgency: [Critical / High / Medium]
Customer impact: [What's broken for them]
History: [Brief background — 2-3 sentences]
What I've tried: [Actions taken so far]
What I need: [Specific help or decision needed]
Deadline: [When this needs to be resolved by]
```
