---
name: kb-article
description: Draft a knowledge base article from a resolved issue or common question. Use when a ticket resolution is worth documenting for self-service, the same question keeps coming up, a workaround needs to be published, or a known issue should be communicated to customers.
argument-hint: "<resolved issue or ticket>"
---

# /kb-article

> If you see unfamiliar placeholders or need to check which tools are connected, see [CONNECTORS.md](../../CONNECTORS.md).

Draft a publish-ready knowledge base article from a resolved support issue, common question, or documented workaround, structured for searchability and self-service.

## Usage

```
/kb-article <resolved issue, ticket reference, or topic description>
```

Examples:
- `/kb-article How to configure SSO with Okta — resolved this for 3 customers last month`
- `/kb-article Ticket #4521 — customer couldn't export data over 10k rows`
- `/kb-article Common question: how to set up webhook notifications`
- `/kb-article Known issue: dashboard charts not loading on Safari 16`

## Workflow

### 1. Understand the Source Material

Parse the input to identify:

- **What was the problem?** The original issue, question, or error
- **What was the solution?** The resolution, workaround, or answer
- **Who does this affect?** User type, plan level, or configuration
- **How common is this?** One-off or recurring issue
- **What article type fits best?** How-to, troubleshooting, FAQ, known issue, or reference (see Article Type Templates below)

If a ticket reference is provided, look up the full context:

- **~~support platform**: Pull the ticket thread, resolution, and any internal notes
- **~~knowledge base**: Check if a similar article already exists (update vs. create new)
- **~~project tracker**: Check if there's a related bug or feature request
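A first pass over the input can be sketched as pulling out a ticket number and suggesting an article type. This is a minimal sketch: the function name `triage_input`, the keyword lists, and the rule order are assumptions, and the suggestion still needs a judgment call.

```python
import re
from typing import Optional, Tuple

# Assumed keyword rules, checked in order; the first match wins.
TYPE_RULES = [
    ("Known Issue", ("known issue",)),
    ("How-to", ("how to",)),
    ("Troubleshooting", ("error", "can't", "couldn't", "not loading")),
    ("FAQ", ("common question",)),
]


def triage_input(text: str) -> Tuple[Optional[str], Optional[str]]:
    """Hypothetical helper: return (ticket number, suggested article type)."""
    match = re.search(r"#(\d+)", text)
    ticket = match.group(1) if match else None

    lowered = text.lower()
    for article_type, keywords in TYPE_RULES:
        if any(keyword in lowered for keyword in keywords):
            return ticket, article_type
    return ticket, None  # No rule matched, so the type must be chosen by hand.


print(triage_input("Ticket #4521: customer couldn't export data over 10k rows"))
# ('4521', 'Troubleshooting')
```

"How to" is checked before "common question" because a question that needs a walkthrough fits the how-to template better than the FAQ one.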

### 2. Draft the Article

Using the article structure, formatting standards, and searchability best practices below:

- Follow the template for the chosen article type (how-to, troubleshooting, FAQ, known issue, or reference)
- Apply the searchability best practices: customer-language title, plain-language opening sentence, exact error messages, common synonyms
- Keep it scannable: headers, numbered steps, short paragraphs

### 3. Generate the Article

Present the draft with metadata:

```
## KB Article Draft

**Title:** [Article title]
**Type:** [How-to / Troubleshooting / FAQ / Known Issue / Reference]
**Category:** [Product area or topic]
**Tags:** [Searchable tags]
**Audience:** [All users / Admins / Developers / Specific plan]

---

[Full article content — using the appropriate template below]

---

### Publishing Notes
- **Source:** [Ticket #, customer conversation, or internal discussion]
- **Existing articles to update:** [If this overlaps with existing content]
- **Review needed from:** [SME or team if technical accuracy needs verification]
- **Suggested review date:** [When to revisit for accuracy]
```
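If drafts are assembled by a script, this layout could be filled in roughly as follows. It is a minimal sketch: the `Draft` class, its field names, the default values, and `render_draft` are hypothetical, while the labels and article types come from the layout above.

```python
from dataclasses import dataclass
from typing import List

ARTICLE_TYPES = {"How-to", "Troubleshooting", "FAQ", "Known Issue", "Reference"}


@dataclass
class Draft:
    """Hypothetical container for one article draft."""
    title: str
    article_type: str
    category: str
    tags: List[str]
    audience: str
    body: str
    source: str
    overlaps: str = "None"      # Assumed default
    reviewer: str = "None"      # Assumed default
    review_date: str = "TBD"    # Assumed default


def render_draft(draft: Draft) -> str:
    """Render metadata, article body, and publishing notes as Markdown."""
    if draft.article_type not in ARTICLE_TYPES:
        raise ValueError(f"Unknown article type: {draft.article_type}")
    return "\n".join([
        "## KB Article Draft",
        "",
        f"**Title:** {draft.title}",
        f"**Type:** {draft.article_type}",
        f"**Category:** {draft.category}",
        f"**Tags:** {', '.join(draft.tags)}",
        f"**Audience:** {draft.audience}",
        "",
        "---",
        "",
        draft.body.strip(),
        "",
        "---",
        "",
        "### Publishing Notes",
        f"- **Source:** {draft.source}",
        f"- **Existing articles to update:** {draft.overlaps}",
        f"- **Review needed from:** {draft.reviewer}",
        f"- **Suggested review date:** {draft.review_date}",
    ])
```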

### 4. Offer Next Steps

After generating the article, offer follow-ups such as:
- "Want me to check if a similar article already exists in your ~~knowledge base?"
- "Should I adjust the technical depth for a different audience?"
- "Want me to draft a companion article (e.g., a how-to to go with this troubleshooting guide)?"
- "Should I create an internal-only version with additional technical detail?"

---

## Article Structure and Formatting Standards

### Universal Article Elements

Every KB article should include:

1. **Title**: Clear, searchable, describes the outcome or problem (not internal jargon)
2. **Overview**: 1-2 sentences explaining what this article covers and who it's for
3. **Body**: Structured content appropriate to the article type
4. **Related articles**: Links to relevant companion content
5. **Metadata**: Category, tags, audience, last updated date
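These five elements can double as a pre-publish checklist. A minimal sketch, assuming an article is held as a dictionary; the key names and `missing_elements` are hypothetical.

```python
from typing import List

# Assumed key names for the elements and metadata fields listed above.
REQUIRED_FIELDS = ("title", "overview", "body", "related_articles")
REQUIRED_METADATA = ("category", "tags", "audience", "last_updated")


def missing_elements(article: dict) -> List[str]:
    """Hypothetical helper: list required elements that are absent or empty."""
    missing = [name for name in REQUIRED_FIELDS if not article.get(name)]
    metadata = article.get("metadata") or {}
    missing += [f"metadata.{name}" for name in REQUIRED_METADATA if not metadata.get(name)]
    return missing


example = {
    "title": "API rate limits and quotas",
    "overview": "Explains the limits that apply to API calls.",
    "body": "Details go here.",
    "related_articles": [],
    "metadata": {"category": "Integrations", "tags": ["api"], "audience": "Developers"},
}
print(missing_elements(example))
# ['related_articles', 'metadata.last_updated']
```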

### Formatting Rules

- **Use headers (H2, H3)** to break content into scannable sections
- **Use numbered lists** for sequential steps
- **Use bullet lists** for non-sequential items
- **Use bold** for UI element names, key terms, and emphasis
- **Use code blocks** for commands, API calls, error messages, and configuration values
- **Use tables** for comparisons, options, or reference data
- **Use callouts/notes** for warnings, tips, and important caveats
- **Keep paragraphs short** — 2-4 sentences max
- **One idea per section** — if a section covers two topics, split it
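The paragraph-length rule is easy to check mechanically. A minimal sketch, assuming articles are written in Markdown; `long_paragraphs` is a hypothetical name, and counting end punctuation only approximates sentence count (abbreviations like "e.g." inflate it).

```python
import re
from typing import List

FENCE = "`" * 3     # Markdown code fence marker
MAX_SENTENCES = 4   # From the "2-4 sentences max" rule

# Headers, list items, table rows, and callouts are not treated as paragraphs.
STRUCTURAL = re.compile(r"\s*(#|[-*] |\d+\. |\||>)")


def long_paragraphs(markdown: str) -> List[str]:
    """Hypothetical helper: return prose paragraphs over the sentence limit."""
    prose, in_fence = [], False
    for line in markdown.splitlines():
        if line.lstrip().startswith(FENCE):
            in_fence = not in_fence
            prose.append("")
        elif in_fence or STRUCTURAL.match(line):
            prose.append("")  # Blank it out so it acts as a paragraph break.
        else:
            prose.append(line)

    flagged = []
    for block in re.split(r"\n\s*\n", "\n".join(prose)):
        block = block.strip()
        # Approximation: count ., !, or ? followed by whitespace or end of text.
        if len(re.findall(r"[.!?](?:\s|$)", block)) > MAX_SENTENCES:
            flagged.append(block)
    return flagged
```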

## Writing for Searchability

Articles are useless if customers can't find them. Optimize every article for search:

### Title Best Practices

| Good Title | Bad Title | Why |
|------------|-----------|-----|
| "How to configure SSO with Okta" | "SSO Setup" | Specific, includes the tool name customers search for |
| "Fix: Dashboard shows blank page" | "Dashboard Issue" | Includes the symptom customers experience |
| "API rate limits and quotas" | "API Information" | Includes the specific terms customers search for |
| "Error: 'Connection refused' when importing data" | "Import Problems" | Includes the exact error message |

### Keyword Optimization

- **Include exact error messages** — customers copy-paste error text into search
- **Use customer language**, not internal terminology — "can't log in" not "authentication failure"
- **Include common synonyms** — "delete/remove", "dashboard/home page", "export/download"
- **Add alternate phrasings** — address the same issue from different angles in the overview
- **Tag with product areas** — make sure category and tags match how customers think about the product
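One way to apply the synonym advice consistently is to expand tags from a shared synonym list. A minimal sketch: the synonym pairs come from the list above, while `expand_tags` and the idea of storing synonyms as tags are assumptions.

```python
import re
from typing import Iterable, List

SYNONYMS = [
    {"delete", "remove"},
    {"dashboard", "home page"},
    {"export", "download"},
]


def expand_tags(text: str, tags: Iterable[str]) -> List[str]:
    """Hypothetical helper: add a whole synonym group when any member appears in the text."""
    lowered = text.lower()
    expanded = {tag.lower() for tag in tags}
    for group in SYNONYMS:
        # Word boundaries keep "remove" from matching inside "removed".
        if any(re.search(rf"\b{re.escape(term)}\b", lowered) for term in group):
            expanded |= group
    return sorted(expanded)


print(expand_tags("How to export data over 10k rows", ["data"]))
# ['data', 'download', 'export']
```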

### Opening Sentence Formula

Start every article with a sentence that restates the problem or task in plain language:

- **How-to**: "This guide shows you how to [accomplish X]."
- **Troubleshooting**: "If you're seeing [symptom], this article explains how to fix it."
- **FAQ**: "[Question in the customer's words]? Here's the answer."
- **Known issue**: "Some users are experiencing [symptom]. Here's what we know and how to work around it."

## Article Type Templates

### How-to Articles

**Purpose**: Step-by-step instructions for accomplishing a task.

**Structure**:
```
# How to [accomplish task]

[Overview — what this guide covers and when you'd use it]

## Prerequisites
- [What's needed before starting]

## Steps
### 1. [Action]
[Instruction with specific details]

### 2. [Action]
[Instruction]

## Verify It Worked
[How to confirm success]

## Common Issues
- [Issue]: [Fix]

## Related Articles
- [Links]
```

**Best practices**:
- Start each step with a verb
- Include the specific path: "Go to Settings > Integrations > API Keys"
- Mention what the user should see after each step ("You should see a green confirmation banner")
- Test the steps yourself or verify with a recent ticket resolution

### Troubleshooting Articles

**Purpose**: Diagnose and resolve a specific problem.

**Structure**:
```
# [Problem description — what the user sees]

## Symptoms
- [What the user observes]

## Cause
[Why this happens — brief, non-jargon explanation]

## Solution
### Option 1: [Primary fix]
[Steps]

### Option 2: [Alternative if Option 1 doesn't work]
[Steps]

## Prevention
[How to avoid this in the future]

## Still Having Issues?
[How to get help]
```

**Best practices**:
- Lead with symptoms, not causes — customers search for what they see
- Provide multiple solutions when possible (most likely fix first)
- Include a "Still having issues?" section that points to support
- If the root cause is complex, keep the customer-facing explanation simple

### FAQ Articles

**Purpose**: Quick answer to a common question.

**Structure**:
```
# [Question — in the customer's words]

[Direct answer — 1-3 sentences]

## Details
[Additional context, nuance, or explanation if needed]

## Related Questions
- [Link to related FAQ]
- [Link to related FAQ]
```

**Best practices**:
- Answer the question in the first sentence
- Keep it concise — if the answer needs a walkthrough, it's a how-to, not an FAQ
- Group related FAQs and link between them

### Known Issue Articles

**Purpose**: Document a known bug or limitation with a workaround.

**Structure**:
```
# [Known Issue]: [Brief description]

**Status:** [Investigating / Workaround Available / Fix In Progress / Resolved]
**Affected:** [Who/what is affected]
**Last updated:** [Date]

## Symptoms
[What users experience]

## Workaround
[Steps to work around the issue, or "No workaround available"]

## Fix Timeline
[Expected fix date or current status]

## Updates
- [Date]: [Update]
```

**Best practices**:
- Keep the status current — nothing erodes trust faster than a stale known issue article
- Update the article when the fix ships and mark it as resolved
- Once resolved, keep the article live for 30 days for customers still searching for the old symptoms
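The 30-day rule can be expressed as a small date check. A minimal sketch: `should_stay_live` is a hypothetical name, and counting day 30 itself as still live is an assumption.

```python
from datetime import date, timedelta
from typing import Optional

RETENTION = timedelta(days=30)
STATUSES = {"Investigating", "Workaround Available", "Fix In Progress", "Resolved"}


def should_stay_live(status: str, resolved_on: Optional[date], today: date) -> bool:
    """Hypothetical helper: open issues stay live; resolved ones stay for 30 days."""
    if status not in STATUSES:
        raise ValueError(f"Unknown status: {status}")
    if status != "Resolved":
        return True
    if resolved_on is None:
        raise ValueError("A resolved issue needs a resolution date")
    # Assumption: the 30th day after resolution is still inside the window.
    return today <= resolved_on + RETENTION


print(should_stay_live("Resolved", date(2024, 3, 1), date(2024, 4, 1)))
# False
```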

## Review and Maintenance Cadence

Knowledge bases decay without maintenance. Follow this schedule:

| Activity | Frequency | Owner or action |
|----------|-----------|-----|
| **New article review** | Before publishing | Peer review + SME for technical content |
| **Accuracy audit** | Quarterly | Support team reviews top-traffic articles |
| **Stale content check** | Monthly | Flag articles not updated in 6+ months |
| **Known issue updates** | Weekly | Update status on all open known issues |
| **Analytics review** | Monthly | Check which articles have low helpfulness ratings or high bounce rates |
| **Gap analysis** | Quarterly | Identify top ticket topics without KB articles |
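The two date-based checks in this schedule (stale content and open known issues) lend themselves to automation. A minimal sketch: `maintenance_flags` and the flag names are hypothetical, and six months is approximated as 182 days.

```python
from datetime import date, timedelta
from typing import List

STALE_AFTER = timedelta(days=182)        # Assumption: 6 months is about 182 days
KNOWN_ISSUE_CADENCE = timedelta(days=7)  # Weekly status updates


def maintenance_flags(last_updated: date, is_open_known_issue: bool, today: date) -> List[str]:
    """Hypothetical helper: return the maintenance checks an article has failed."""
    age = today - last_updated
    flags = []
    if age >= STALE_AFTER:
        flags.append("stale")
    if is_open_known_issue and age > KNOWN_ISSUE_CADENCE:
        flags.append("status update overdue")
    return flags


print(maintenance_flags(date(2024, 1, 1), True, date(2024, 7, 15)))
# ['stale', 'status update overdue']
```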

### Article Lifecycle

1. **Draft**: Written, needs review
2. **Published**: Live and available to customers
3. **Needs update**: Flagged for revision (product change, feedback, or age)
4. **Archived**: No longer relevant but preserved for reference
5. **Retired**: Removed from the knowledge base
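These stages can be modeled as a small state machine so that, for example, a draft is never archived without being published first. A minimal sketch: the five stages come from the list above, but the allowed transitions and the names `Stage` and `advance` are assumptions.

```python
from enum import Enum


class Stage(Enum):
    DRAFT = "Draft"
    PUBLISHED = "Published"
    NEEDS_UPDATE = "Needs update"
    ARCHIVED = "Archived"
    RETIRED = "Retired"


# Assumed transitions; adjust them to match your review process.
TRANSITIONS = {
    Stage.DRAFT: {Stage.PUBLISHED},
    Stage.PUBLISHED: {Stage.NEEDS_UPDATE, Stage.ARCHIVED},
    Stage.NEEDS_UPDATE: {Stage.PUBLISHED, Stage.ARCHIVED},
    Stage.ARCHIVED: {Stage.PUBLISHED, Stage.RETIRED},
    Stage.RETIRED: set(),  # Terminal: the article has been removed.
}


def advance(current: Stage, target: Stage) -> Stage:
    """Hypothetical helper: return the new stage, or raise if the move is not allowed."""
    if target not in TRANSITIONS[current]:
        raise ValueError(f"Cannot move from {current.value} to {target.value}")
    return target
```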

### When to Update vs. Create New

**Update existing** when:
- The product changed and steps need refreshing
- The article is mostly right but missing a detail
- Feedback indicates customers are confused by a specific section
- A better workaround or solution was found

**Create new** when:
- A new feature or product area needs documentation
- A resolved ticket reveals a gap — no article exists for this topic
- The existing article covers too many topics and should be split
- A different audience needs the same information explained differently
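The two lists reduce to a short decision rule: update unless there is nothing to update, the existing article is too broad, or the audience differs. A minimal sketch, with a hypothetical function name and parameters.

```python
def update_or_create(article_exists: bool, too_broad: bool, different_audience: bool) -> str:
    """Hypothetical helper: return "update" or "create" for a resolved topic."""
    if not article_exists:
        return "create"  # New feature, or a gap revealed by a ticket
    if too_broad:
        return "create"  # Split the existing article
    if different_audience:
        return "create"  # Same information, explained differently
    return "update"      # Refresh steps, add a detail, or swap in a better fix


print(update_or_create(article_exists=True, too_broad=False, different_audience=False))
# update
```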

## Linking and Categorization Taxonomy

### Category Structure

Organize articles into a hierarchy that matches how customers think:

```
Getting Started
├── Account setup
├── First-time configuration
└── Quick start guides

Features & How-tos
├── [Feature area 1]
├── [Feature area 2]
└── [Feature area 3]

Integrations
├── [Integration 1]
├── [Integration 2]
└── API reference

Troubleshooting
├── Common errors
├── Performance issues
└── Known issues

Billing & Account
├── Plans and pricing
├── Billing questions
└── Account management
```
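To keep the **Category** field consistent across drafts, a tree in this format could be parsed and used for validation. A minimal sketch, assuming a two-level tree and a `Parent > Child` notation for categories; `parse_taxonomy` and `is_valid_category` are hypothetical names.

```python
from typing import Dict, List

BRANCHES = ("├──", "└──")


def parse_taxonomy(tree: str) -> Dict[str, List[str]]:
    """Hypothetical helper: turn a two-level text tree into {parent: [children]}."""
    taxonomy: Dict[str, List[str]] = {}
    current = None
    for raw in tree.splitlines():
        line = raw.strip()
        if not line:
            continue
        if line.startswith(BRANCHES):
            if current is None:
                raise ValueError(f"Subcategory without a parent: {line}")
            taxonomy[current].append(line[3:].strip())  # Drop the 3-character branch.
        else:
            current = line
            taxonomy[current] = []
    return taxonomy


def is_valid_category(taxonomy: Dict[str, List[str]], path: str) -> bool:
    """Check an assumed "Parent > Child" path against the taxonomy."""
    parent, _, child = path.partition(" > ")
    return child in taxonomy.get(parent, [])


TREE = """
Troubleshooting
├── Common errors
├── Performance issues
└── Known issues
"""
print(is_valid_category(parse_taxonomy(TREE), "Troubleshooting > Known issues"))
# True
```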

### Linking Best Practices

- **Link from troubleshooting to how-to**: "For setup instructions, see [How to configure X]"
- **Link from how-to to troubleshooting**: "If you encounter errors, see [Troubleshooting X]"
- **Link from FAQ to detailed articles**: "For a full walkthrough, see [Guide to X]"
- **Link from known issues to workarounds**: Keep the chain from problem to solution short
- **Use relative links** within the KB — they survive restructuring better than absolute URLs
- **Avoid circular links** — if A links to B, B shouldn't link back to A unless both are genuinely useful entry points
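The last two practices can be audited with a short script. A minimal sketch, assuming Markdown articles in one flat folder that link to each other by filename; `audit_links`, the filenames, and the `kb.example.com` host are hypothetical.

```python
import re
from typing import Dict, List, Tuple
from urllib.parse import urlparse

LINK = re.compile(r"\[[^\]]*\]\(([^)\s]+)\)")  # Captures the target of [text](target)

Pairs = List[Tuple[str, str]]


def audit_links(articles: Dict[str, str], kb_host: str) -> Tuple[Pairs, Pairs]:
    """Hypothetical helper: return (mutually linked pairs, absolute links into the KB)."""
    links = {name: set(LINK.findall(text)) for name, text in articles.items()}
    mutual = {
        (min(a, b), max(a, b))
        for a, targets in links.items()
        for b in targets
        if b != a and a in links.get(b, set())
    }
    absolute = [
        (name, target)
        for name, targets in links.items()
        for target in targets
        if urlparse(target).netloc == kb_host
    ]
    return sorted(mutual), sorted(absolute)


# Hypothetical articles and host.
articles = {
    "sso-setup.md": "See [Troubleshooting SSO](sso-errors.md).",
    "sso-errors.md": "See [How to configure SSO](sso-setup.md).",
    "sso-faq.md": "See [the guide](https://kb.example.com/sso-setup).",
}
mutual, absolute = audit_links(articles, "kb.example.com")
```

Mutual pairs are reported for review rather than rejected, since some of them are intentional.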

## KB Writing Best Practices

1. Write for the customer who is frustrated and searching for an answer — be clear, direct, and helpful
2. Every article should be findable through search using the words a customer would type
3. Test your articles — follow the steps yourself or have someone unfamiliar with the topic follow them
4. Keep articles focused — one problem, one solution. Split if an article is growing too long
5. Maintain aggressively — a wrong article is worse than no article
6. Track what's missing — every ticket that could have been a KB article is a content gap
7. Measure impact — articles that don't get traffic or don't reduce tickets need to be improved or retired
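Tracking what's missing can start as a simple count of ticket topics that have no matching article. A minimal sketch, assuming each ticket carries one topic label; `content_gaps` and the sample labels are hypothetical.

```python
from collections import Counter
from typing import Iterable, List, Set, Tuple


def content_gaps(ticket_topics: Iterable[str], covered: Set[str]) -> List[Tuple[str, int]]:
    """Hypothetical helper: uncovered topics, highest ticket volume first."""
    counts = Counter(topic for topic in ticket_topics if topic not in covered)
    return counts.most_common()


# Illustrative labels only, not real ticket data.
tickets = ["sso", "export", "sso", "webhooks", "export", "export"]
print(content_gaps(tickets, covered={"sso"}))
# [('export', 3), ('webhooks', 1)]
```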
