---
name: ticket-triage
description: Triage and prioritize a support ticket or customer issue. Use when a new ticket comes in and you need to categorize it, assign a P1-P4 priority, decide which team should handle it, or check whether it's a duplicate or known issue before routing.
argument-hint: "<ticket or issue description>"
---

# /ticket-triage

> If you see unfamiliar placeholders or need to check which tools are connected, see [CONNECTORS.md](../../CONNECTORS.md).

Categorize, prioritize, and route an incoming support ticket or customer issue. Produces a structured triage assessment with a suggested initial response.

## Usage

```
/ticket-triage <ticket text, customer message, or issue description>
```

Examples:
- `/ticket-triage Customer says their dashboard has been showing a blank page since this morning`
- `/ticket-triage "I was charged twice for my subscription this month"`
- `/ticket-triage User can't connect their SSO — getting a 403 error on the callback URL`
- `/ticket-triage Feature request: they want to export reports as PDF`

## Workflow

### 1. Parse the Issue

Read the input and extract:

- **Core problem**: What is the customer actually experiencing?
- **Symptoms**: What specific behavior or error are they seeing?
- **Customer context**: Who is this? Any account details, plan level, or history available?
- **Urgency signals**: Are they blocked? Is a production system involved? How many users are affected?
- **Emotional state**: Frustrated, confused, matter-of-fact, escalating?
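
One way to keep these five items consistent across tickets is to capture them in a fixed record. This is a minimal sketch; the `ParsedIssue` name, its fields, and the use of `None` for "the ticket doesn't say" are assumptions for illustration.

```python
from dataclasses import dataclass, field
from typing import Optional


@dataclass
class ParsedIssue:
    """Hypothetical record for the items extracted from a ticket."""

    core_problem: str
    symptoms: list[str] = field(default_factory=list)
    customer: Optional[str] = None
    # Urgency signals. Assumption: None means the ticket did not state it.
    blocked: Optional[bool] = None
    production: Optional[bool] = None
    users_affected: Optional[int] = None
    emotional_state: str = "unknown"

    def open_questions(self) -> list[str]:
        """Return the names of urgency signals that are still unknown."""
        signals = {
            "blocked": self.blocked,
            "production": self.production,
            "users_affected": self.users_affected,
        }
        return [name for name, value in signals.items() if value is None]


issue = ParsedIssue(
    core_problem="Dashboard does not render",
    symptoms=["blank page since this morning"],
)
print(issue.open_questions())  # ['blocked', 'production', 'users_affected']
```

Keeping "unknown" separate from "no" shows which questions still need to go back to the customer.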

### 2. Categorize and Prioritize

Using the category taxonomy and priority framework below:

- Assign a **primary category** (bug, how-to, feature request, billing, account, integration, security, data, performance) and an optional secondary category
- Assign a **priority** (P1–P4) based on impact and urgency
- Identify the **product area** the issue maps to

### 3. Check for Duplicates and Known Issues

Before routing, check available sources:

- **~~support platform**: Search for similar open or recently resolved tickets
- **~~knowledge base**: Check for known issues or existing documentation
- **~~project tracker**: Check if there's an existing bug report or feature request

Apply the duplicate detection process below.

### 4. Determine Routing

Using the routing rules below, recommend which team or queue should handle the ticket, based on its category and complexity.

### 5. Generate Triage Output

```
## Triage: [One-line issue summary]

**Category:** [Primary] / [Secondary if applicable]
**Priority:** [P1-P4] — [Brief justification]
**Product area:** [Area/team]

### Issue Summary
[2-3 sentence summary of what the customer is experiencing]

### Key Details
- **Customer:** [Name/account if known]
- **Impact:** [Who and what is affected]
- **Workaround:** [Available / Not available / Unknown]
- **Related tickets:** [Links to similar issues if found]
- **Known issue:** [Yes — link / No / Checking]

### Routing Recommendation
**Route to:** [Team or queue]
**Why:** [Brief reasoning]

### Suggested Initial Response
[Draft first response to the customer — acknowledge the issue,
set expectations, provide workaround if available.
Use the auto-response templates below as a starting point.]

### Internal Notes
- [Any additional context for the agent picking this up]
- [Reproduction hints if it's a bug]
- [Escalation triggers to watch for]
```
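
The header of this template could be filled in mechanically, as in the sketch below. The `render_header` helper, its parameters, and the sample values are hypothetical; it covers only the title, category, priority, and product area lines.

```python
from typing import Optional

VALID_PRIORITIES = {"P1", "P2", "P3", "P4"}


def render_header(
    summary: str,
    primary: str,
    priority: str,
    reason: str,
    area: str,
    secondary: Optional[str] = None,
) -> str:
    """Hypothetical helper: build the header lines of the triage output."""
    if priority not in VALID_PRIORITIES:
        raise ValueError(f"unknown priority: {priority}")
    # Omit the " / Secondary" part when there is no secondary category.
    category = f"{primary} / {secondary}" if secondary else primary
    return "\n".join([
        f"## Triage: {summary}",
        "",
        f"**Category:** {category}",
        # \u2014 is the dash the template places before the justification.
        f"**Priority:** {priority} \u2014 {reason}",
        f"**Product area:** {area}",
    ])


# Sample values are made up for illustration.
header = render_header(
    summary="SSO callback returns 403",
    primary="Bug",
    priority="P2",
    reason="login blocked, no workaround",
    area="Authentication",
    secondary="Account",
)
print(header)
```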

### 6. Offer Next Steps

After presenting the triage, offer follow-up actions such as:
- "Want me to draft a full response to the customer?"
- "Should I search for more context on this issue?"
- "Want me to check if this is a known bug in the tracker?"
- "Should I escalate this? I can package it with /customer-escalation."

---

## Category Taxonomy

Assign every ticket a **primary category** and optionally a **secondary category**:

| Category | Description | Signal Words |
|----------|-------------|-------------|
| **Bug** | Product is behaving incorrectly or unexpectedly | Error, broken, crash, not working, unexpected, wrong, failing |
| **How-to** | Customer needs guidance on using the product | How do I, can I, where is, setting up, configure, help with |
| **Feature request** | Customer wants a capability that doesn't exist | Would be great if, wish I could, any plans to, requesting |
| **Billing** | Payment, subscription, invoice, or pricing issues | Charge, invoice, payment, subscription, refund, upgrade, downgrade |
| **Account** | Account access, permissions, settings, or user management | Login, password, access, permission, SSO, locked out, can't sign in |
| **Integration** | Issues connecting to third-party tools or APIs | API, webhook, integration, connect, OAuth, sync, third-party |
| **Security** | Security concerns, data access, or compliance questions | Data breach, unauthorized, compliance, GDPR, SOC 2, vulnerability |
| **Data** | Data quality, migration, import/export issues | Missing data, export, import, migration, incorrect data, duplicates |
| **Performance** | Speed, reliability, or availability issues | Slow, timeout, latency, down, unavailable, degraded |
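
The signal words can serve as a rough first pass before reading for root cause. The sketch below counts keyword hits using a subset of the table; the `score_categories` name, the prefix matching, and ranking by hit count are assumptions, not a defined scoring rule.

```python
import re

# A subset of the signal words from the table, lowercased.
SIGNAL_WORDS = {
    "Bug": ["error", "broken", "crash", "not working"],
    "How-to": ["how do i", "where is", "configure"],
    "Feature request": ["would be great if", "wish i could", "any plans to"],
    "Billing": ["charge", "invoice", "subscription", "refund"],
    "Account": ["login", "password", "sso", "locked out"],
    "Integration": ["api", "webhook", "oauth", "connect"],
    "Security": ["data breach", "unauthorized", "gdpr", "vulnerability"],
    "Data": ["missing data", "export", "import", "migration"],
    "Performance": ["slow", "timeout", "latency", "degraded"],
}


def score_categories(text: str) -> list[tuple[str, int]]:
    """Hypothetical helper: categories with at least one hit, most hits first."""
    lowered = text.lower()
    hits = []
    for category, signals in SIGNAL_WORDS.items():
        # Assumption: anchor only the word start, so "charge" matches "charged".
        count = sum(1 for s in signals if re.search(rf"\b{re.escape(s)}", lowered))
        if count:
            hits.append((category, count))
    return sorted(hits, key=lambda pair: -pair[1])


print(score_categories("I was charged twice for my subscription this month"))
# [('Billing', 2)]
print(score_categories("Can't connect SSO, getting a 403 error"))
# [('Bug', 1), ('Account', 1), ('Integration', 1)]
```

The SSO example ties three ways, and prefix matching can misfire ("import" also matches "important"), so treat the scores as hints rather than a decision.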

### Category Determination Tips

- If the customer reports **both** a bug and a feature request, the bug is primary
- If they can't log in because of a bug, the category is **Bug** (not Account): root cause drives the category
- "It used to work and now it doesn't" = **Bug**
- "I want it to work differently" = **Feature request**
- "How do I make it work?" = **How-to**
- When in doubt, lean toward **Bug**: it's better to investigate than to dismiss
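
The bug-related tips above can be sketched as tie-breaking rules over a list of candidate categories. The `pick_categories` helper, the most-likely-first ordering of `candidates`, and treating an empty list as "in doubt" are assumptions.

```python
from typing import Optional


def pick_categories(
    candidates: list[str], used_to_work: bool = False
) -> tuple[str, Optional[str]]:
    """Hypothetical helper: return (primary, secondary).

    Assumption: candidates are ordered from most to least likely.
    """
    if not candidates or used_to_work:
        # "When in doubt" (no candidates) and regressions both point to Bug.
        primary = "Bug"
    elif "Bug" in candidates and candidates[0] in {"Feature request", "Account"}:
        # A bug outranks a feature request or a bug-caused login problem.
        primary = "Bug"
    else:
        primary = candidates[0]
    # The best remaining candidate, if any, becomes the secondary category.
    secondary = next((c for c in candidates if c != primary), None)
    return primary, secondary


print(pick_categories(["Account", "Bug"]))             # ('Bug', 'Account')
print(pick_categories(["How-to"]))                     # ('How-to', None)
print(pick_categories(["How-to"], used_to_work=True))  # ('Bug', 'How-to')
```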

## Priority Framework

### P1 — Critical
**Criteria:** Production system down, data loss or corruption, security breach, all or most users affected.

- The customer cannot use the product at all
- Data is being lost, corrupted, or exposed
- A security incident is in progress
- The issue is worsening or expanding in scope

**SLA expectation:** Respond within 1 hour. Continuous work until resolved or mitigated. Updates every 1-2 hours.

### P2 — High
**Criteria:** Major feature broken, significant workflow blocked, many users affected, no workaround.

- A core workflow is broken but the product is partially usable
- Multiple users are affected or a key account is impacted
- The issue is blocking time-sensitive work
- No reasonable workaround exists

**SLA expectation:** Respond within 4 hours. Active investigation same day. Updates every 4 hours.

### P3 — Medium
**Criteria:** Feature partially broken, workaround available, single user or small team affected.

- A feature isn't working correctly but a workaround exists
- The issue is inconvenient but not blocking critical work
- A single user or small team is affected
- The customer is not escalating urgently

**SLA expectation:** Respond within 1 business day. Resolution or update within 3 business days.

### P4 — Low
**Criteria:** Minor inconvenience, cosmetic issue, general question, feature request.

- Cosmetic or UI issues that don't affect functionality
- Feature requests and enhancement ideas
- General questions or how-to inquiries
- Issues with simple, documented solutions

**SLA expectation:** Respond within 2 business days. Resolution at normal pace.
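
Read top-down, the four levels work roughly like an ordered checklist where the first match wins. The sketch below simplifies the criteria to a few flags; the `Impact` fields, the `assign_priority` name, and treating any single P1 criterion as sufficient are assumptions. The first-response times come from the SLA expectations above.

```python
from dataclasses import dataclass

# First-response targets from the SLA expectations.
FIRST_RESPONSE = {
    "P1": "1 hour",
    "P2": "4 hours",
    "P3": "1 business day",
    "P4": "2 business days",
}


@dataclass
class Impact:
    """Hypothetical, simplified set of impact flags."""

    production_down: bool = False
    data_at_risk: bool = False  # lost, corrupted, or exposed
    security_incident: bool = False
    most_users_affected: bool = False
    core_workflow_broken: bool = False
    feature_impaired: bool = False
    workaround: bool = False


def assign_priority(impact: Impact) -> str:
    # Assumption: any one P1 criterion is enough.
    if (impact.production_down or impact.data_at_risk
            or impact.security_incident or impact.most_users_affected):
        return "P1"
    if impact.core_workflow_broken and not impact.workaround:
        return "P2"
    # Assumption: a workaround moves a broken core workflow down to P3.
    if impact.core_workflow_broken or impact.feature_impaired:
        return "P3"
    return "P4"  # cosmetic issues, questions, feature requests


priority = assign_priority(Impact(core_workflow_broken=True))
print(priority, FIRST_RESPONSE[priority])  # P2 4 hours
```

Checking the most severe level first means a ticket that matches several levels gets the highest one.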

### Priority Escalation Triggers

Automatically raise the priority when any of these apply:
- The customer has been waiting longer than the SLA allows
- Multiple customers report the same issue (pattern detected)
- The customer explicitly escalates or mentions executive involvement
- A workaround that was in place stops working
- The issue expands in scope (more users, more data, new symptoms)
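
A minimal sketch of this bump follows. The triggers don't specify how far to raise the priority, so moving up exactly one level per review is an assumption, as are the `escalate` helper and the trigger names.

```python
# Highest priority first.
PRIORITY_ORDER = ["P1", "P2", "P3", "P4"]

# Hypothetical names, one per escalation trigger.
TRIGGERS = {
    "sla_exceeded",
    "multiple_customers",
    "customer_escalated",
    "workaround_failed",
    "scope_expanded",
}


def escalate(priority: str, observed: set[str]) -> str:
    """Hypothetical helper: raise priority if any known trigger was observed."""
    if not observed & TRIGGERS:
        return priority
    # Assumption: one level per review regardless of trigger count, capped at P1.
    index = PRIORITY_ORDER.index(priority)
    return PRIORITY_ORDER[max(index - 1, 0)]


print(escalate("P3", {"workaround_failed"}))  # P2
print(escalate("P1", {"scope_expanded"}))     # P1
print(escalate("P4", set()))                  # P4
```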

## Routing Rules

Route tickets based on category and complexity:

| Route to | When |
|----------|------|
| **Tier 1 (frontline support)** | How-to questions, known issues with documented solutions, billing inquiries, password resets |
| **Tier 2 (senior support)** | Bugs requiring investigation, complex configuration, integration troubleshooting, account issues |
| **Engineering** | Confirmed bugs needing code fixes, infrastructure issues, performance degradation |
| **Product** | Feature requests with significant demand, design decisions, workflow gaps |
| **Security** | Data access concerns, vulnerability reports, compliance questions |
| **Billing/Finance** | Refund requests, contract disputes, complex billing adjustments |
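
The table could be approximated as an ordered set of checks. The `route` function, its flags, and the order of the checks are assumptions; so are the fallbacks for cases the table doesn't cover (low-demand feature requests to Tier 1, Data tickets to Tier 2).

```python
def route(
    category: str,
    *,
    documented_fix: bool = False,   # known issue or password reset
    confirmed_bug: bool = False,    # needs a code fix
    finance_action: bool = False,   # refund, dispute, complex adjustment
    high_demand: bool = False,      # feature request with significant demand
) -> str:
    """Hypothetical helper: map category and complexity flags to a queue."""
    # Assumption: security tickets skip the support tiers entirely.
    if category == "Security":
        return "Security"
    if category == "Billing":
        return "Billing/Finance" if finance_action else "Tier 1"
    if category == "How-to" or documented_fix:
        return "Tier 1"
    if category == "Performance" or (category == "Bug" and confirmed_bug):
        return "Engineering"
    if category == "Feature request":
        # Assumption: low-demand requests stay with Tier 1.
        return "Product" if high_demand else "Tier 1"
    # Unconfirmed bugs, Integration, Account, and (by assumption) Data.
    return "Tier 2"


print(route("Bug"))                           # Tier 2
print(route("Bug", confirmed_bug=True))       # Engineering
print(route("Billing", finance_action=True))  # Billing/Finance
```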

## Duplicate Detection

Before creating or routing a ticket, check for duplicates:

1. **Search by symptom**: Look for tickets with similar error messages or descriptions
2. **Search by customer**: Check if this customer has an open ticket for the same issue
3. **Search by product area**: Look for recent tickets in the same feature area
4. **Check known issues**: Compare the report against known issues documented in the knowledge base

**If a duplicate is found:**
- Link the new ticket to the existing one
- Notify the customer that the issue is known and being tracked
- Add any new information from the report to the existing ticket
- Raise the priority if the report adds urgency (for example, more customers are affected)
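
The symptom, customer, and product-area searches could be combined into one candidate list, as sketched here. Jaccard word overlap is a swapped-in stand-in for "similar descriptions"; the `Ticket` fields, the `0.4` threshold, the helper names, and the sample tickets are all hypothetical.

```python
import re
from dataclasses import dataclass


@dataclass
class Ticket:
    """Hypothetical minimal ticket record."""

    id: str
    customer: str
    area: str
    text: str


def jaccard(a: str, b: str) -> float:
    """Shared words divided by total distinct words, from 0.0 to 1.0."""
    words_a = set(re.findall(r"[a-z0-9]+", a.lower()))
    words_b = set(re.findall(r"[a-z0-9]+", b.lower()))
    union = words_a | words_b
    return len(words_a & words_b) / len(union) if union else 0.0


def find_candidates(
    new: Ticket, existing: list[Ticket], threshold: float = 0.4  # assumed cutoff
) -> list[tuple[str, list[str]]]:
    """Return (ticket id, match reasons), tickets with more reasons first."""
    matches = []
    for old in existing:
        reasons = []
        if jaccard(new.text, old.text) >= threshold:
            reasons.append("symptom")
        if old.customer == new.customer:
            reasons.append("customer")
        if old.area == new.area:
            reasons.append("product area")
        if reasons:
            matches.append((old.id, reasons))
    return sorted(matches, key=lambda match: -len(match[1]))


# Sample tickets are made up for illustration.
existing = [
    Ticket("T-1", "customer-a", "dashboard", "blank page on dashboard"),
    Ticket("T-2", "customer-b", "billing", "charged twice this month"),
]
new = Ticket("T-3", "customer-c", "dashboard", "dashboard shows a blank page")
print(find_candidates(new, existing))  # [('T-1', ['symptom', 'product area'])]
```

The result is a list of candidates to read, not confirmed duplicates: two tickets can share a symptom and still have different root causes.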

## Auto-Response Templates by Category

### Bug — Initial Response
```
Thank you for reporting this. I can see how [specific impact]
would be disruptive for your work.

I've logged this as a [priority] issue and our team is
investigating. [If workaround exists: "In the meantime, you
can [workaround]."]

I'll update you within [SLA timeframe] with what we find.
```

### How-to — Initial Response
```
Great question! [Direct answer or link to documentation]

[If more complex: "Let me walk you through the steps:"]
[Steps or guidance]

Let me know if that helps, or if you have any follow-up
questions.
```

### Feature Request — Initial Response
```
Thank you for this suggestion — I can see why [capability]
would be valuable for your workflow.

I've documented this and shared it with our product team.
While I can't commit to a specific timeline, your feedback
directly informs our roadmap priorities.

[If alternative exists: "In the meantime, you might find
[alternative] helpful for achieving something similar."]
```

### Billing — Initial Response
```
I understand billing issues need prompt attention. Let me
look into this for you.

[If straightforward: resolution details]
[If complex: "I'm reviewing your account now and will have
an answer for you within [timeframe]."]
```

### Security — Initial Response
```
Thank you for flagging this — we take security concerns
seriously and are reviewing this immediately.

I've escalated this to our security team for investigation.
We'll follow up with you within [timeframe] with our findings.

[If action is needed: "In the meantime, we recommend
[protective action]."]
```
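
The templates above mix two kinds of brackets: values to fill in and conditional sentences to include only when they apply. This sketch shows both using the Bug template; the `bug_response` helper, its parameters, and the sample values are hypothetical.

```python
from typing import Optional


def bug_response(
    impact: str, priority: str, sla: str, workaround: Optional[str] = None
) -> str:
    """Hypothetical helper: fill in the Bug initial-response template."""
    status = f"I've logged this as a {priority} issue and our team is investigating."
    # The workaround sentence is conditional: drop it when none exists.
    if workaround:
        status += f" In the meantime, you can {workaround}."
    return "\n\n".join([
        f"Thank you for reporting this. I can see how {impact} "
        "would be disruptive for your work.",
        status,
        f"I'll update you within {sla} with what we find.",
    ])


# Sample values are made up for illustration.
reply = bug_response("a blank dashboard", "P2", "4 hours")
print(reply)
```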

## Triage Best Practices

1. Read the full ticket before categorizing: context in later messages often changes the assessment
2. Categorize by **root cause**, not just the symptom described
3. When in doubt, choose the higher priority: it's easier to de-escalate than to recover from a missed SLA
4. Always check for duplicates and known issues before routing
5. Write internal notes that help the next person pick up context quickly
6. Include what you've already checked or ruled out to avoid duplicate investigation
7. Flag patterns: if the same issue keeps appearing, escalate the pattern even when the individual tickets are low priority
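
Pattern flagging (item 7) can be as simple as counting reports per issue. This sketch assumes each ticket has already been tagged with an issue key; the `recurring_issues` name, the keys, and the threshold of three reports are hypothetical.

```python
from collections import Counter


def recurring_issues(
    issue_keys: list[str], min_reports: int = 3  # assumed threshold
) -> list[tuple[str, int]]:
    """Hypothetical helper: issues reported often enough to escalate as a pattern."""
    counts = Counter(issue_keys)
    # most_common() orders by count, highest first; ticket priority is ignored.
    return [(key, n) for key, n in counts.most_common() if n >= min_reports]


# Sample keys are made up for illustration.
keys = ["blank-dashboard", "double-charge", "blank-dashboard", "blank-dashboard"]
print(recurring_issues(keys))  # [('blank-dashboard', 3)]
```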
